# Agents Charter
Source: https://modelcontextprotocol.io/community/interest-groups/agents

Charter for the MCP Agents Interest Group.

## Group Type

**Interest Group**

## Mission Statement

The Agents Interest Group (IG) exists to make interactions with agent-backed systems
interoperable over MCP. Today, these systems are typically exposed as ordinary
tools or through framework-specific integrations, leaving durable execution,
capability discovery, delegation, and multi-turn interaction to ad hoc conventions.
The IG evaluates which of the remaining gaps require protocol support. Based on
production use cases and prototypes, the group will recommend how to evolve the
protocol or create additional extensions, or it will document how existing MCP
primitives should be used consistently.
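A minimal sketch of one such ad hoc convention: an agent exposed as an ordinary tool
that carries multi-turn state in a tool-specific argument. The message shape follows
MCP's JSON-RPC `tools/call` request and result. The tool name `ask_agent`, the
`conversation_id` field, the handler, and the stub agent are hypothetical and are not
a proposal of this group.

```python
import itertools

# Hypothetical tool definition for an agent exposed as an ordinary MCP tool.
ASK_AGENT_TOOL = {
    "name": "ask_agent",
    "description": "Send one message to a backing agent.",
    "inputSchema": {
        "type": "object",
        "properties": {
            "message": {"type": "string"},
            # Assumption: a server-specific handle, not defined by the protocol.
            "conversation_id": {"type": "string"},
        },
        "required": ["message"],
    },
}

_ids = itertools.count(1)
_history: dict[str, list[str]] = {}  # conversation_id -> messages received so far


def handle_tools_call(request: dict) -> dict:
    """Hypothetical handler: answer one tools/call request with a stub agent."""
    args = request["params"]["arguments"]
    # Start a new conversation unless the caller echoes an existing handle.
    conversation_id = args.get("conversation_id") or f"conv-{next(_ids)}"
    turns = _history.setdefault(conversation_id, [])
    turns.append(args["message"])
    return {
        "jsonrpc": "2.0",
        "id": request["id"],
        "result": {
            "resultType": "complete",
            # The stub agent only reports which turn it is on.
            "content": [{"type": "text", "text": f"turn {len(turns)}"}],
            "structuredContent": {"conversation_id": conversation_id},
        },
    }


def call(request_id: int, arguments: dict) -> dict:
    """Hypothetical client helper: build the request and return its result."""
    request = {
        "jsonrpc": "2.0",
        "id": request_id,
        "method": "tools/call",
        "params": {
            "name": ASK_AGENT_TOOL["name"],
            "arguments": arguments,
            "_meta": {
                "io.modelcontextprotocol/protocolVersion": "2026-07-28",
                "io.modelcontextprotocol/clientInfo": {
                    "name": "example-client",
                    "version": "1.0.0",
                },
                "io.modelcontextprotocol/clientCapabilities": {},
            },
        },
    }
    return handle_tools_call(request)["result"]


first = call(1, {"message": "Plan the migration"})
handle = first["structuredContent"]["conversation_id"]
# The conversation continues only if the caller knows to send the handle back.
second = call(2, {"message": "Now estimate it", "conversation_id": handle})
```

Another server could name, scope, or expire that handle differently, so a client has
to learn the convention tool by tool.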

## Scope

### In Scope

* **Agents Extension Evaluation**: Evaluate agent-backed MCP use cases, including
  agent-as-tool, remote-agent, and supervisor/sub-agent patterns, to determine
  whether an Agents Extension is needed to complement Tasks.
* **Prototypes and Proposals**: Develop narrowly scoped proofs of concept where they
  help determine whether to introduce an Agents Extension, evolve Tasks, or rely on
  existing MCP primitives.
* **Cross-Cutting Concerns**: Coordinate with relevant groups when evaluated agent
  use cases raise questions about tasks, transport, events, skills, authorization,
  metadata, or external interoperability.
* **Documentation**: Document agent-backed MCP use cases, findings, and any
  recommendations produced by the group.

### Out of Scope

* Building or standardizing general-purpose agent frameworks and runtimes, including
  internal choices about planning, memory, model selection, and orchestration. The
  group focuses on behavior at MCP interoperability boundaries rather than host or
  server implementation internals.
* Transport wire formats and session mechanics, which are owned by the Transports
  Working Group (WG).
* Tasks, general event delivery, and callback mechanisms, which are owned by the
  Tasks and Events WG.

The charter does not predetermine where inference or agent loops run, or whether a
particular capability belongs in Tasks, an Agents Extension, or existing MCP
primitives. The IG evaluates those questions through its discussions.

### Related Groups

* **[Transports WG](/community/working-groups/transports)** -
  Task polling, multi-round-trip requests, stateless operation, and request
  association depend on transport and message-flow semantics.
* **[Tasks and Events WG](/community/working-groups/tasks-events)** -
  That group owns Tasks, along with proactive notifications of task status and
  completion. The IG provides use cases and requirements as input.

## Leadership

| Role | Name | Organization | GitHub | Term |
| - | - | - | - | - |
| Facilitator | Luca Chang | Amazon Web Services | [@LucaButBoring](https://github.com/LucaButBoring) | Initial |

## Membership

| Name | Organization | GitHub | Discord | Level |
| - | - | - | - | - |
| Luca Chang | Amazon Web Services | [@LucaButBoring](https://github.com/LucaButBoring) | | Facilitator |

## Operations

| Meeting | Frequency | Duration | Purpose |
| - | - | - | - |
| Working Session | Weekly | 30 minutes | Technical discussion, research, and proposal review |

Meetings are listed at
[meet.modelcontextprotocol.io](https://meet.modelcontextprotocol.io).

Discord: `#agents-wg`

## Resources

* Group repository:
  [modelcontextprotocol/agents-wg](https://github.com/modelcontextprotocol/agents-wg)

## Discussion Topics

| Item | Status | Target Date | Champion |
| - | - | - | - |
| Agents Extension evaluation and recommendation | In Progress | | TBD |
| Two-level agent definition proof of concept | In Progress | | [@LucaButBoring](https://github.com/LucaButBoring), [@madhaviai](https://github.com/madhaviai) |

### Planned Outputs

* The group publishes an evaluation of whether an Agents Extension is needed to
  complement Tasks, supported by documented use cases and relevant prototype
  evidence.
* Based on that evaluation, the group recommends evolving Tasks, recommends an
  Agents Extension, or documents how existing MCP primitives are sufficient.
* Any proposed agent protocol surface is evaluated through prototypes and
  implementation feedback before it is advanced.

## Changelog

| Date | Change |
| - | - |
| 2026-08-04 | Initial charter (as the Agents WG) |
| 2026-10-16 | Converted to an Interest Group. Tasks scope moved to the Tasks and Events WG. |