# Authorization Charter
Source: https://modelcontextprotocol.io/community/interest-groups/auth

Charter for the MCP Authorization Interest Group.

## Group Type

**Interest Group**

## Mission Statement

The Authorization Interest Group (IG) is the single chartered venue for MCP authorization work. It brings together MCP implementers, identity-provider (IdP) vendors, and security practitioners to surface real-world authorization problems and decide whether they are worth solving and whether they belong in MCP. It also gives authors a reliable place to present [SEPs](/community/sep-guidelines), [ext-auth](https://github.com/modelcontextprotocol/ext-auth) drafts, prototypes, and deployment results for cross-topic feedback. This charter defines the scope. Discussion and rough consensus happen in one channel and one recurring call, and the work products are drafts and demos rather than new standing groups.

## Scope

### In Scope

* **Deployment experience reports**: how implementers have integrated the current authorization spec (OAuth 2.1, [RFC 9728](https://www.rfc-editor.org/rfc/rfc9728) Protected Resource Metadata, [RFC 7591](https://www.rfc-editor.org/rfc/rfc7591) Dynamic Client Registration, Client ID Metadata Documents) with real authorization servers, and where it falls short
* **Extension interoperability reports**: results of pairing independent implementations of the [ext-auth](https://github.com/modelcontextprotocol/ext-auth) extensions end to end (for example, an IdP, client, and authorization server completing the [Enterprise-Managed Authorization](/extensions/auth/enterprise-managed-authorization) Identity Assertion JWT Authorization Grant (ID-JAG) exchange), including IdP capability gaps, workarounds, and input to conformance scenarios
* **Enterprise identity integration**: requirements and friction points when connecting MCP servers to enterprise IdPs (Okta, Entra ID, Ping, Keycloak, etc.), including SSO, tenant isolation, and admin consent flows
* **Delegated and agentic access**: use cases for on-behalf-of token exchange, downstream resource access, audience restriction, and consent when an MCP client acts through chains of agents or tools
* **Scope and permission granularity**: whether and how MCP servers should advertise fine-grained scopes (per-tool, per-resource), how clients should request and present them, and how to express authorization more finely than scope strings allow (Rich Authorization Requests, structured denials, remediation hints)
* **Credentials for non-HTTP transports**: patterns for stdio, WebSocket, and future transports where the HTTP authorization spec does not directly apply
* **Client identity and registration**: operator experience with Dynamic Client Registration, Client ID Metadata Documents, software statements, and pre-registered clients
* **Threat modelling input**: cataloguing authorization-related attack surfaces (token confusion, confused-deputy attacks, audience mismatch, redirect handling) to inform the Security Best Practices documentation
* **SEP and draft feedback**: authorization-related SEPs, ext-auth drafts, reference implementations, and demos are presented on the call and in `#auth-ig` threads for feedback before and during the [SEP process](/community/sep-guidelines); the IG's rough consensus is recorded in meeting notes for sponsors and Core Maintainers to draw on
* **Problem statements and requirements**: use-case catalogues and recommendations shared in `#auth-ig` threads and on SEP pull requests for consumption by SEP authors
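
To make two of these topics concrete (Protected Resource Metadata discovery and audience mismatch), here is a minimal sketch of the checks a deployment report might describe. The well-known path and the `resource` and `authorization_servers` fields come from RFC 9728. The helper names and `example.com` URLs are hypothetical, and the sketch assumes the authorization server sets the token's `aud` claim to the MCP server's resource URL.

```python
from urllib.parse import urlsplit, urlunsplit

WELL_KNOWN = "/.well-known/oauth-protected-resource"


def metadata_url(resource: str) -> str:
    """Hypothetical helper: insert the well-known suffix between host and path."""
    parts = urlsplit(resource)
    # A lone "/" after the host is dropped before the suffix is inserted.
    path = "" if parts.path == "/" else parts.path
    return urlunsplit((parts.scheme, parts.netloc, WELL_KNOWN + path, parts.query, ""))


def authorization_servers(resource: str, metadata: dict) -> list:
    """Hypothetical client-side check: reject metadata naming another resource."""
    if metadata.get("resource") != resource:
        raise ValueError("metadata describes a different resource")
    return list(metadata.get("authorization_servers", []))


def audience_matches(claims: dict, resource: str) -> bool:
    """Hypothetical server-side check, run on already-verified token claims."""
    aud = claims.get("aud", [])
    # A JWT "aud" claim may be a single string or an array of strings.
    audiences = [aud] if isinstance(aud, str) else aud
    # Assumption: the issuer uses the resource URL as the audience value.
    return resource in audiences


RESOURCE = "https://mcp.example.com/mcp"  # hypothetical MCP server URL
print(metadata_url(RESOURCE))
# https://mcp.example.com/.well-known/oauth-protected-resource/mcp
```

The sketch omits fetching the metadata and verifying the token's signature, issuer, and expiry, all of which a real deployment would also need.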

### Out of Scope

* **Accepting SEPs or extensions**: the IG gives feedback and signals support. SEP sponsorship follows the [SEP guidelines](/community/sep-guidelines), and acceptance remains with Maintainers and Core Maintainers
* **Authentication of end users to MCP clients**: how a host application authenticates its own users is a host concern, not a protocol concern
* **Transport security (TLS, mTLS, certificate handling)**: belongs to the Transports WG
* **Server identity, provenance, and trust signalling**: belongs to the Server Card / Registry efforts
* **End-user product configuration walk-throughs**: the IG discusses patterns, not step-by-step setup for individual IdP products. Vendor-reported constraints on what an authorization server or IdP can or cannot implement *are* in scope as deployment experience
* **Competitively sensitive or non-public business information**, per the [MCP Antitrust Policy](/community/antitrust)

### Related Groups

* **[Security IG](/community/interest-groups/security)**: token-audience confusion, issuer validation, and account-linking risks sit at the boundary between the two groups
* **[Transports WG](/community/working-groups/transports)**: authorization is currently specified at the HTTP transport level; changes to transports affect where credentials are carried
* **Agents IG**: delegated/on-behalf-of access and consent for multi-agent chains overlap heavily with agentic use cases
* **[Server Card WG](/community/working-groups/server-card) / [Registry](/community/working-groups/registry)**: client and server identity, discovery metadata, and trust establishment intersect with how authorization servers and resource servers are located and verified
* **SDK Maintainers**: SDKs ship the auth client implementations; IG findings should inform cross-SDK auth ergonomics and defaults
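
As an illustration of the overlap with multi-agent chains, the sketch below reads a delegation chain from a token. It assumes delegation is recorded with the nested `act` (actor) claim from OAuth 2.0 Token Exchange (RFC 8693), which is one possible mechanism and not one this charter prescribes. The helper name and the subject and agent identifiers are hypothetical.

```python
def delegation_chain(claims: dict) -> list:
    """Hypothetical helper: list actors from the current one back to the earliest."""
    chain = []
    actor = claims.get("act")
    # The outermost "act" is the current actor; nested ones are prior actors.
    while actor is not None:
        # Assumption: every actor in the chain is identified by a "sub" member.
        chain.append(actor["sub"])
        actor = actor.get("act")
    return chain


# Hypothetical claims: a user delegated to a planner, which delegated to a tool agent.
claims = {
    "sub": "user@example.com",
    "act": {"sub": "tool-agent", "act": {"sub": "planner-agent"}},
}
print(delegation_chain(claims))
# ['tool-agent', 'planner-agent']
```

RFC 8693 treats the nested prior actors as informational: access control decisions consider only the top-level claims and the current actor.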

## Leadership

| Role | Name | Organization | GitHub | Term |
| - | - | - | - | - |
| Facilitator | Aaron Parecki | Okta | [@aaronpk](https://github.com/aaronpk) | Initial |
| Facilitator | Darin McAdams | Amazon | [@D-McAdams](https://github.com/D-McAdams) | Initial |
| Facilitator | Paul Carleton | Anthropic | [@pcarleton](https://github.com/pcarleton) | Initial |

## Membership

Open to anyone; no formal membership or approval step is required to join the channel, attend calls, or contribute. The group particularly seeks identity-provider vendors, MCP client and server implementers shipping authorization support, and operators integrating MCP with enterprise IdPs.

Join the `#auth-ig` channel on the [MCP Contributors Discord](/community/communication#discord) and start or join a thread for your topic. Calls are open and attendance is optional; asynchronous participation in Discord threads is equally valued.

## Operations

| Meeting | Frequency | Duration | Purpose |
| - | - | - | - |
| Auth IG Call | Every 2 weeks | 45 min | Agenda-driven: problem pitches, SEP and draft progress, demos, deployment reports |

Discord: [#auth-ig](https://discord.com/channels/1358869848138059966/1360835991749001368)

### One channel, threads per topic

All authorization discussion happens in `#auth-ig`, with one Discord thread per topic (for example a SEP number, a draft name, or a deployment pairing). There are no per-topic channels. Meeting agendas and notes live in the channel's per-call agenda thread, with a link cross-posted to [GitHub Discussions](https://github.com/modelcontextprotocol/modelcontextprotocol/discussions) as the [group governance rules](/community/working-interest-groups) require.

### Agenda-driven calls

The call keeps a fixed slot every two weeks, but each meeting is built from its agenda:

1. A facilitator opens an agenda thread in `#auth-ig` ahead of each call. Anyone may request a slot by replying with the topic, the ask (feedback, decision, awareness), and the time needed.
2. Facilitators agree the agenda and hand out time slots before the call.
3. If the agenda is thin, the call is cancelled in the thread and the slot is kept for next time.

Typical slots are a problem pitch, a progress update on a SEP or ext-auth draft, a demo of a prototype or reference implementation, or a deployment or interoperability report from implementers of a shipped extension.

### From problem to SEP

Two standing questions are asked of every problem pitch before anyone invests in a SEP:

* **Is this a problem worth solving?** Is there real deployment demand, and is the gap in the protocol rather than in one product?
* **Does it belong here?** Is the right home the core specification, an official extension in ext-auth, an unofficial extension, or an upstream standards body?

When the answer to both is yes, the proposer drafts a SEP or ext-auth pull request through the normal [SEP process](/community/sep-guidelines), obtains sponsorship as the [SEP guidelines](/community/sep-guidelines#sponsors) describe, and returns to the call to present progress and demos as the draft matures.

The IG does not charter a sub-group, channel, or meeting series per topic. Contributors who already meet separately on a topic are welcome to keep doing so and to bring outcomes back to the call as agenda slots. A separate [Working Group](/community/working-interest-groups) can still be proposed through the standard process when a deliverable needs its own decision rights, but that is the exception rather than the default path.

## Deliverables & Success Metrics

The IG's outputs are the drafts and demos that pass through it: authorization SEPs and ext-auth specifications with recorded IG feedback, reference implementations and conformance scenarios, interoperability and deployment reports, and published meeting notes. The IG stewards [modelcontextprotocol/ext-auth](https://github.com/modelcontextprotocol/ext-auth), where authorization extension specifications land via PR. Success looks like authorization proposals reaching Core Maintainer review with cross-topic feedback already incorporated, and shipped extensions accumulating independent interoperable implementations.

### Consolidated channels

The following Discord channels previously hosted authorization sub-groups. They are archived (read-only) as of this re-charter, and their topics continue as `#auth-ig` threads and agenda slots. The [Enterprise-Managed Authorization (EMA) IG](/community/interest-groups/enterprise-managed-authorization) is folded into this group on the same basis: EMA implementers present interoperability and deployment progress in slots on the call rather than in a separate standing group.

| Former channel | Topic | State at consolidation | Continues as |
| - | - | - | - |
| `#auth-wg-client-registration` | Dynamic Client Registration, Client ID Metadata Documents, software statements, pre-registration | Completed | `#auth-ig` threads as needed |
| `#auth-wg-mixup-protection` | Authorization-server mix-up and token-audience confusion mitigations | Completed | `#auth-ig` threads as needed |
| `#auth-wg-profiles` | Client Credentials, Enterprise-Managed Authorization, DPoP, Workload Identity Federation extensions | Completed | `#auth-ig` DPoP and Workload Identity Federation threads |
| `#auth-wg-tool-scopes` | Per-tool scope advertisement, step-up authorization, client-side scope accumulation | Active | `#auth-ig` thread |
| `#auth-wg-fine-grained-authz` | Rich Authorization Requests ([RFC 9396](https://www.rfc-editor.org/rfc/rfc9396)), structured denials, remediation hints | Active | `#auth-ig` SEP-2643 / fine-grained authorization thread |
| `#auth-wg-improve-devx` | Best-practices guidance and tutorials beyond the normative spec | Dormant | `#auth-ig` threads as needed |
| `#enterprise-managed-auth-ig` | EMA extension interoperability (IdP, client, authorization server) | Active | `#auth-ig` EMA interop thread and deployment-report slots |
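
Two of the active topics in this table, client-side scope accumulation and Rich Authorization Requests, can be contrasted with a short sketch. The first helper assumes the server signals step-up with an RFC 6750 `insufficient_scope` challenge; the second builds an RFC 9396 `authorization_details` parameter. The helper names, scope strings, URL, and the `example_tool_call` type are hypothetical and do not reflect any SEP draft.

```python
import json
import re
from urllib.parse import urlencode


def step_up_scopes(granted: list, www_authenticate: str) -> list:
    """Hypothetical helper: merge already granted scopes with newly required ones."""
    # Simplified parser: assumes one challenge with quoted, unescaped values.
    params = dict(re.findall(r'(\w+)="([^"]*)"', www_authenticate))
    if params.get("error") != "insufficient_scope":
        return list(granted)
    required = params.get("scope", "").split()
    # dict.fromkeys removes duplicates while preserving order.
    return list(dict.fromkeys([*granted, *required]))


def rar_parameter(resource: str, tool: str) -> str:
    """Hypothetical helper: request access to one tool as structured data."""
    detail = {
        "type": "example_tool_call",  # assumption: a type the server would define
        "locations": [resource],
        "actions": ["invoke"],  # assumption: an action name for that type
        "identifier": tool,
    }
    # The parameter value is a JSON array, form-encoded for the request.
    return urlencode({"authorization_details": json.dumps([detail])})


challenge = 'Bearer error="insufficient_scope", scope="files:write"'
print(step_up_scopes(["files:read"], challenge))
# ['files:read', 'files:write']
```

Requesting the union of old and new scopes aims to keep the step-up token usable for operations that already worked, at the cost of tokens that grow broader over a session. The structured form can instead name a single tool at a single location.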

## Changelog

| Date | Change |
| - | - |
| 2026-11-10 | SEP sponsorship statements defer to the [SEP guidelines](/community/sep-guidelines) |
| 2026-08-17 | Re-charter: single venue and channel for authorization work; agenda-driven calls; SEP feedback in scope; `#auth-wg-*` channels and the Enterprise-Managed Authorization IG folded in |
| 2026-06-02 | Initial charter |