# Enterprise Interest Group Charter
Source: https://modelcontextprotocol.io/community/interest-groups/enterprise

Charter for the MCP Enterprise Interest Group.

## Group Type

**Interest Group**

## Mission Statement

The Enterprise IG identifies and documents the requirements gaps that enterprises encounter when deploying MCP in production. As MCP adoption scales across regulated industries and large organizations, enterprise teams repeatedly hit needs that the protocol does not yet address, in areas such as authentication integration, identity propagation, audit and compliance, gateway behavior, scalability and resilience, and configuration management. The group brings together enterprise practitioners to capture these gaps as problem statements and structured recommendations, and to channel them to the relevant Working Groups for specification work. Governance and best-practice patterns may emerge from these discussions, but the group's core mandate is surfacing protocol-level requirements, not maintaining a general best-practices catalog.

All discussions and sessions are protocol-focused and vendor-neutral. The Enterprise IG is not a venue for product pitches or vendor-specific marketing. Participants contribute as practitioners sharing deployment experience and requirements, not as representatives promoting commercial solutions.

## Scope

### In Scope

* **Enterprise Requirements Gaps (overarching focus)**: The group's primary mandate is to identify enterprise deployment requirements that the MCP protocol does not address today and to turn them into problem statements and recommendations for the relevant Working Groups. Each requirement is captured with the enterprise opportunity it represents, not only the pain point, since closing these gaps is what unlocks broader enterprise adoption and value. The specific domains below are explored through that lens; governance and best-practice patterns are documented only where they surface a protocol-level gap.
* **Enterprise Authentication and Identity**: Discussion of enterprise-managed auth patterns, including identity provider (IdP) integration (SSO, SAML, OIDC), token lifecycle management, On-Behalf-Of (OBO) token exchange flows, and fine-grained authorization via Rich Authorization Requests (RAR). Requirements are gathered to inform the Authorization IG and related Specification Enhancement Proposals (SEPs).
* **Identity Propagation and Session Context**: Definition of how verified identity is surfaced and conveyed across MCP clients, servers, and downstream services for policy enforcement and audit. This includes spawned-agent and delegated-agent use cases: identity lineage, least privilege for child agents, descendant revocation, and auditability across multi-agent chains. The domain is adjacent to authentication but distinct in focus.
* **Audit, Observability, and Compliance**: Exploration of standardized audit trail formats for MCP tool invocations, integration with enterprise SIEM and observability platforms, and evidence generation for compliance frameworks (SOC 2, HIPAA, GDPR, EU AI Act). Includes sector-specific compliance patterns such as the handling of protected health information (PHI) and data flows scoped by a Business Associate Agreement (BAA) in healthcare environments.
* **Gateway and Proxy Behavior**: Documentation of enterprise deployment patterns where MCP traffic routes through API gateways, load balancers, reverse proxies, and security proxies. With the move to a stateless protocol core in the 2026-07-28 release, the focus shifts from session affinity to gaps that persist in a stateless model: header and context propagation, authorization handoff across proxies, and policy enforcement at the gateway.
* **Scalability and Resilience**: Running MCP at enterprise scale across regions and availability zones. With the stateless core enabling horizontal scaling without sticky sessions, the focus is on failover, load distribution, and reliability for mission-critical deployments.
* **MCP in Enterprise Architecture**: Definition of how MCP fits into broader enterprise architecture, including integration with existing middleware, data platforms, and agent orchestration layers.
* **Configuration Portability and Deployment**: Discussion of challenges in deploying MCP servers across heterogeneous client environments, multi-tenant configuration patterns, and enterprise-scale rollout practices.
* **Interceptors and Middleware**: Exploration of use cases for request/response interception in MCP pipelines, including PII redaction, compliance validation, content filtering, and hallucination detection. Gathering requirements that may inform future specification work on middleware patterns.
* **Problem Statements and Use Cases**: Documentation of enterprise pain points and production failure scenarios (anonymized) to build an evidence base for prioritizing specification work.
* **Recommendations to Working Groups**: Providing structured input from enterprise practitioners to the Authorization IG, Security IG, Gateways IG, and other groups on enterprise-specific requirements.
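
The delegated-agent concerns listed under Identity Propagation (identity lineage, least privilege for child agents, descendant revocation, and auditability) can be made concrete with a minimal in-memory sketch. Everything in it is hypothetical: the `AgentRegistry` class, the agent IDs, the scope strings, and the audit record fields are illustrative assumptions, not part of MCP or any proposed SEP.

```python
from typing import Dict, FrozenSet, List, Optional, Set


class AgentRegistry:
    """Hypothetical registry of agents and their delegation chains."""

    def __init__(self) -> None:
        self.parent: Dict[str, Optional[str]] = {}
        self.scopes: Dict[str, FrozenSet[str]] = {}
        self.revoked: Set[str] = set()
        self.audit: List[dict] = []  # assumed record shape, not a standard format

    def register_root(self, agent_id: str, scopes: Set[str]) -> None:
        self.parent[agent_id] = None
        self.scopes[agent_id] = frozenset(scopes)

    def spawn(self, parent_id: str, child_id: str, scopes: Set[str]) -> None:
        if child_id in self.parent:
            raise ValueError(f"{child_id} already exists")
        if not self.is_active(parent_id):
            raise PermissionError(f"{parent_id} is revoked")
        # Least privilege: a child may hold only a subset of its parent's scopes.
        if not set(scopes) <= self.scopes[parent_id]:
            raise PermissionError("child scopes exceed parent scopes")
        self.parent[child_id] = parent_id
        self.scopes[child_id] = frozenset(scopes)

    def lineage(self, agent_id: str) -> List[str]:
        """Return the delegation chain from the root down to agent_id."""
        chain: List[str] = []
        current: Optional[str] = agent_id
        while current is not None:
            chain.append(current)
            current = self.parent[current]
        return chain[::-1]

    def revoke(self, agent_id: str) -> None:
        self.revoked.add(agent_id)

    def is_active(self, agent_id: str) -> bool:
        # Descendant revocation: any revoked ancestor disables the agent.
        return not any(a in self.revoked for a in self.lineage(agent_id))

    def authorize(self, agent_id: str, scope: str) -> bool:
        allowed = self.is_active(agent_id) and scope in self.scopes[agent_id]
        # Record the full chain so each decision is traceable to the root.
        self.audit.append(
            {"lineage": self.lineage(agent_id), "scope": scope, "allowed": allowed}
        )
        return allowed


# Hypothetical agent IDs and scopes.
registry = AgentRegistry()
registry.register_root("root", {"crm:read", "crm:write"})
registry.spawn("root", "planner", {"crm:read"})
registry.spawn("planner", "fetcher", {"crm:read"})

before = registry.authorize("fetcher", "crm:read")
registry.revoke("planner")
after = registry.authorize("fetcher", "crm:read")
print(before, after)  # True False
```

Checking the lineage at decision time, rather than marking every descendant on revocation, means one revocation covers the whole subtree. The sketch assumes a single shared registry; conveying the same lineage across independent clients, servers, and downstream services is the kind of gap the group aims to document.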

### Out of Scope

* Writing or owning SEPs. The Enterprise IG produces problem statements, use cases, and recommendations. Concrete specification changes are driven through the appropriate Working Groups.
* Product-specific or vendor-specific solutions. Discussions must remain vendor-neutral and focused on protocol-level patterns.
* General MCP support or onboarding. The group focuses on enterprise deployment challenges, not introductory MCP topics.
* Duplicating the Authorization IG's specification work. The Enterprise IG gathers enterprise auth requirements and feeds them to the Authorization IG rather than proposing auth protocol changes.

### Related Groups

#### Working Groups

* **[Transports WG](/community/working-groups/transports)**: Transport-level needs for enterprise support (non-functional requirements such as latency and horizontal scaling) are bundled and provided as input to the Transports WG.
* **Extensions WG**: Requirements for extensions other than authorization are bundled and provided as input to the Extensions WG.

#### Interest Groups

* **[Authorization IG](/community/interest-groups/auth)**: Enterprise auth requirements (IdP integration, OBO flows, RAR) are gathered and provided as input to the Authorization IG's specification work.
* **Security IG**: Overlapping interest in runtime security, tool poisoning, and credential management. The Enterprise IG focuses on the organizational and governance dimensions; the Security IG focuses on threat models and protocol-level mitigations.
* **Gateways IG**: Direct overlap on gateway/proxy behavior patterns. The Enterprise IG provides enterprise deployment context; the Gateways IG focuses on technical gateway specifications.
* **Financial Services IG**: Several enterprise concerns (compliance, audit, regulated environments) overlap with the FS-IG. Cross-posting and joint sessions will be coordinated where appropriate.
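
To illustrate the OBO and RAR requirements passed to the Authorization IG, here is a minimal sketch of a token request body, assuming the OBO flow uses OAuth 2.0 Token Exchange (RFC 8693) and the IdP accepts an `authorization_details` parameter (RFC 9396) on that grant. The helper name, token values, resource URL, and the `example_crm_access` type are hypothetical; this is not an MCP-defined flow, and client authentication is omitted.

```python
import json
from typing import List
from urllib.parse import urlencode

TOKEN_EXCHANGE = "urn:ietf:params:oauth:grant-type:token-exchange"
ACCESS_TOKEN = "urn:ietf:params:oauth:token-type:access_token"


def build_obo_request(user_token: str, server_token: str,
                      resource: str, actions: List[str]) -> str:
    """Hypothetical helper: return a form-encoded token exchange body."""
    # RAR entry; "example_crm_access" is an assumed, deployment-defined type.
    details = [{
        "type": "example_crm_access",
        "locations": [resource],
        "actions": actions,
    }]
    return urlencode({
        "grant_type": TOKEN_EXCHANGE,
        "subject_token": user_token,      # the user being acted for
        "subject_token_type": ACCESS_TOKEN,
        "actor_token": server_token,      # the party acting on their behalf
        "actor_token_type": ACCESS_TOKEN,
        "resource": resource,             # the downstream service
        # Assumption: the IdP accepts RAR on the token exchange grant.
        "authorization_details": json.dumps(details),
    })


# Placeholder tokens and URL, for illustration only.
body = build_obo_request("user-token", "server-token",
                         "https://crm.example.com/api", ["read"])
print(body)
```

Sending both a subject token and an actor token keeps the user and the acting server distinguishable, while `authorization_details` narrows the request to specific actions on a specific service.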

## Leadership

| Role | Name | Organization | GitHub | Term |
| - | - | - | - | - |
| Facilitator | Raghu Chandra | Independent | [@raghu-chandra-mcp](https://github.com/raghu-chandra-mcp) | 6 months |
| Facilitator | Yannj_Fr | MCPApps Builders | [@yannj-fr](https://github.com/yannj-fr) | 6 months |

## Membership

| Name | Organization | GitHub | Discord | Level |
| - | - | - | - | - |
| Raghu Chandra | Independent | [@raghu-chandra-mcp](https://github.com/raghu-chandra-mcp) | raghu.chandra | Facilitator |
| Yannj_Fr | MCPApps Builders | [@yannj-fr](https://github.com/yannj-fr) | yannj_fr | Facilitator |
| Peder H P | Saxo Bank | [@pederhp](https://github.com/pederhp) | | Participant |
| Derek Lewis | Silex Data Solutions | [@derekelewis](https://github.com/derekelewis) | dlewis.io | Participant |
| Aman s | Independent Researcher; Blue Shield of California | [@aman210122](https://github.com/aman210122) | | Participant |
| Ola | Nordstrom / MCP Maintainer | [@olaservo](https://github.com/olaservo) | | Participant |
| Varun | TraceForce | [@vawadhwa88](https://github.com/vawadhwa88) | | Participant |
| Markus Mueller | Boomi | [@mquadrat](https://github.com/mquadrat) | | Participant |
| Aaron Parecki | Okta | [@aaronpk](https://github.com/aaronpk) | | Participant |
| cayerbe | GNS-Foundation | [@GNS-Foundation](https://github.com/GNS-Foundation) | cayerbe | Participant |
| Anishma | EmpowerID | [@anishma](https://github.com/anishma) | | Participant |
| Lin Sun | Solo.io | [@linsun](https://github.com/linsun) | | Participant |
| Joey Orlando | Archestra | [@joeyorlando](https://github.com/joeyorlando) | | Participant |

## Operations

| Meeting | Frequency | Duration | Purpose |
| - | - | - | - |
| Working Session | Monthly | 60 min | Use case discussion, pain point cataloging, cross-group coordination |

Discord: #enterprise-ig

### Decision Process for Recommendations

The Enterprise IG produces non-binding use cases, problem statements, and functional and non-functional requirements. To keep the process clear and avoid downstream debates, the group follows these rules:

* **Problem statements and use cases** are contributed asynchronously via GitHub Discussions or Discord threads and reviewed during monthly meetings.
* **Recommendations to Working Groups** are finalized through lazy consensus among participants: each recommendation is posted on GitHub for a 7-day review period and is considered approved if no objections are raised.
* **Facilitators** are responsible for packaging approved recommendations and delivering them to the relevant Working Group or Interest Group.
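
The lazy-consensus rule above can be sketched as a small status check. The function name, status labels, and dates are hypothetical, and two details are assumptions the charter does not spell out: the review closes exactly seven days after posting, and only objections raised before that point block approval.

```python
from datetime import date, timedelta
from typing import Iterable

REVIEW_PERIOD = timedelta(days=7)  # review length stated in the charter


def recommendation_status(posted: date, objections: Iterable[date],
                          today: date) -> str:
    """Hypothetical helper; the status labels are illustrative."""
    closes = posted + REVIEW_PERIOD
    # Assumption: only objections raised inside the window block approval.
    if any(posted <= raised < closes for raised in objections):
        return "objected"
    # Silence counts as consent only once the window has closed.
    return "approved" if today >= closes else "in review"


posted = date(2026, 5, 1)  # example date
print(recommendation_status(posted, [], date(2026, 5, 5)))  # in review
print(recommendation_status(posted, [], date(2026, 5, 8)))  # approved
print(recommendation_status(posted, [date(2026, 5, 3)], date(2026, 5, 8)))  # objected
```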

## Deliverables (Optional)

As an Interest Group, the Enterprise IG does not produce binding deliverables. The following are planned discussion outputs:

| Item | Status | Target Date | Champion |
| - | - | - | - |
| Enterprise Pain Points Catalog | Planned | Q2 2026 | Raghu Chandra |
| Healthcare & Compliance Use Cases (PHI, BAA) | Planned | Q3 2026 | Aman s |
| Enterprise Auth Requirements (input to Authorization IG) | Planned | Q3 2026 | TBD |
| Gateway Deployment Patterns Document | Planned | Q3 2026 | TBD |

## Changelog

| Date | Change |
| - | - |
| 2026-04-13 | Initial charter filed |