# Financial Services Charter
Source: https://modelcontextprotocol.io/community/interest-groups/financial-services

Charter for the MCP Financial Services Interest Group.

## Group Type

**Interest Group**

## Mission Statement

The Financial Services Interest Group (FSIG) brings together participants from regulated financial institutions to identify shared MCP
adoption and interoperability problems, exchange implementation experience, and connect those needs to existing protocol capabilities and
community work. By default, FSIG first identifies how existing MCP primitives and publicly shareable industry patterns address a problem,
then brings any unresolved protocol gap to the appropriate Working Group (WG). Where a widely acknowledged problem has a clear potential
deliverable but no WG covers it, FSIG helps gather cross-community interest and contributors to propose a WG through [MCP group governance](/community/working-interest-groups#forming-a-group).

FSIG may discuss and recommend potential solutions, and collaborate with relevant Working Groups to prototype approaches, including
exploratory finance-specific extensions.

## Scope

### In Scope

* **Auditability and operational control**: identifying what a financial institution needs to know about an MCP tool call to review an
  action or investigate an incident
* **Data lineage and citation**: identifying how clients can trace financial data returned through MCP to its source and preserve
  citations when presenting it
* **Data handling**: examining what information a client needs when a tool result contains data subject to usage or redistribution
  restrictions
* **Problem discovery and shared implementation experience**: collecting cross-institution use cases, documenting common constraints, and
  sharing public examples of how existing MCP primitives and complementary implementation patterns can be combined within the current spec
* **Solution exploration**: discussing and, where useful, prototyping possible approaches or experimental extensions to test feasibility
  and clarify requirements, without treating FSIG as the default owner of standards-track deliverables
* **Interoperability across institutions**: identifying reusable patterns and gaps while avoiding institution-specific prescriptions or
  duplicative protocol development
* **WG collaboration and referrals**: connecting unresolved problems, evidence, and interested participants to the existing WGs
  responsible for the relevant technical scope
* **New WG incubation**: when a broadly relevant gap has no existing WG, gathering interest from other Interest Groups (IGs) and the wider
  community, potential contributors, and a clear problem statement to support a proposed WG under the [group formation
  rules](/community/working-interest-groups#forming-a-group)
* **SEP input**: contributing problem statements, use cases, implementation experience, and draft proposals to Specification Enhancement
  Proposals (SEPs) in collaboration with relevant WGs
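
As one illustration of the data lineage and data handling items above, the minimal sketch below attaches a source and a usage label to
each content block of a tool result through `_meta`, so a client can preserve citations and tell restricted data apart. The
`com.example/...` keys, their values, the URIs, and the helper functions are hypothetical; neither MCP nor FSIG defines them.

```python
from typing import Any

# Hypothetical `_meta` keys: assumptions for illustration, not MCP-defined names.
SOURCE_KEY = "com.example/source"
USAGE_KEY = "com.example/usage"

# A tool result mixing a public filing with licensed data (placeholder text and URIs).
tool_result: dict[str, Any] = {
    "resultType": "complete",
    "content": [
        {
            "type": "text",
            "text": "<figure from a public filing>",
            "_meta": {
                SOURCE_KEY: {"uri": "https://example.com/filing", "period": "FY2025"},
                USAGE_KEY: "unrestricted",
            },
        },
        {
            "type": "text",
            "text": "<licensed market data>",
            "_meta": {
                SOURCE_KEY: {"uri": "https://example.com/feed", "period": "2025-12-31"},
                USAGE_KEY: "no-redistribution",
            },
        },
    ],
    "isError": False,
}


def cite(block: dict[str, Any]) -> str:
    """Render a text block with its citation, or flag that the source is missing."""
    source = block.get("_meta", {}).get(SOURCE_KEY)
    if source is None:
        return f"{block['text']} [source unknown]"
    return f"{block['text']} [{source['uri']}, {source['period']}]"


def redistributable(result: dict[str, Any]) -> list[dict[str, Any]]:
    """Keep only blocks explicitly labeled unrestricted; unlabeled blocks are withheld."""
    return [
        block
        for block in result["content"]
        if block.get("_meta", {}).get(USAGE_KEY) == "unrestricted"
    ]


for shareable in redistributable(tool_result):
    print(cite(shareable))
```

Labeling each block rather than the whole result lets a client apply a restriction only to the data it covers. The sketch withholds
unlabeled blocks, which is one conservative choice among several.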

### Out of Scope

* **Independent ownership of standards-track protocol changes**: FSIG does not independently sponsor SEPs or substitute for a WG's
  delegated technical decision-making and delivery role; exploratory solutions and extensions may inform WG work
* **Competitively sensitive or non-public business information**: pricing, costs, margins, customer lists, market segmentation, and
  competitive strategy, per the [MCP Antitrust Policy](/community/antitrust)
* **General security threat modeling**: MCP-wide attack-surface analysis belongs to the [Security IG](/community/interest-groups/security);
  FSIG provides financial-sector requirements as input and draws on the Security IG's threat models
* **Authorization protocol mechanics**: OAuth flows, scopes, client registration, and token handling belong to the [Authorization
  IG](/community/interest-groups/auth)
* **Product-specific compliance guides**: step-by-step configuration for an individual host application, cloud platform, or institution is
  documentation for that product rather than protocol work
* **Legal, regulatory, and commercial advice or coordination**: legal interpretation, regulatory policy positions, procurement, commercial
  terms, and engagement with regulators or industry bodies on their behalf

### Related Groups

* **[Security IG](/community/interest-groups/security)**: FSIG shares financial-sector incident review use cases with this group and draws
  on its threat models
* **[Authorization IG](/community/interest-groups/auth)**: identity and access control for sensitive financial data sit at the boundary
  between the two groups
* **[Tool Annotations IG](/community/interest-groups/tool-annotations)**: trust and sensitivity annotations are directly relevant to
  financial tool exposure; FSIG provides requirements as input
* **[Interceptors WG](/community/working-groups/interceptors)**: FSIG brings use cases involving the observation of tool calls to this
  group
* **[Registry WG](/community/working-groups/registry)**: server provenance and publishing metadata intersect with financial supply-chain
  and admission concerns

## Leadership

| Role | Name | Organization | GitHub | Term |
| - | - | - | - | - |
| Facilitator | Sambhav Kothari | Bloomberg | [@sambhav](https://github.com/sambhav) | Initial |
| Facilitator | Peder Holdgaard Pedersen | Saxo Bank | [@PederHP](https://github.com/PederHP) | Initial |

## Membership

| Name | Organization | GitHub | Discord | Level |
| - | - | - | - | - |
| Xin Fu | Bloomberg | [@imfing](https://github.com/imfing) | *TBD* | Participant |
| Kengo Arao | Bloomberg | [@KengoA](https://github.com/KengoA) | *TBD* | Participant |
| King Yew Choo | True Primary | [@kingyewchoo](https://github.com/kingyewchoo) | kingyewchoo | Participant |

Membership is open to anyone. Join the `#financial-services-ig` channel on the [MCP Contributors Discord](/community/communication#discord).
Calls are open, and no approval is required to attend or contribute. The group especially welcomes contributors from regulated institutions
who can bring real-world deployment constraints and help advance proposals.

## Operations

FSIG initially meets **monthly, for up to 60 minutes**, as an open industry forum for sharing common problems, exchanging experience with
existing MCP capabilities, and helping participants find relevant Working Groups and opportunities to contribute. Facilitators may revisit
the cadence if recurring topics, sustained interest, or the volume of proposed agenda items warrants more frequent meetings.

Meetings use a lightweight, community-driven agenda, not fixed time allocations. Recurring prompts may include introductions and ways to get
involved, shared problems, existing approaches using MCP primitives, relevant WG/IG work, and follow-ups. Facilitators invite agenda
suggestions in a thread in `#financial-services-ig` ahead of each meeting; anyone can reply with topics or questions. The discussion remains
free-flowing, with Facilitators helping route detailed technical work to WGs.

The agenda or a link to it is posted in the GitHub Discussions Meeting Notes category before the meeting, and notes are published to that
discussion within 48 hours, as required by [MCP meeting governance](/community/working-interest-groups#meetings-and-channels). Calendar
entries are published at least seven days ahead, meetings are open to all, and the Code of Conduct and Antitrust Policy apply. This
Discord-first agenda workflow follows the approaches used by the [Security IG](/community/interest-groups/security) and [Authorization IG](/community/interest-groups/auth).

Discord: [#financial-services-ig](https://discord.gg/modelcontextprotocol)

## Discussion Topics

The following topics illustrate areas relevant to MCP adoption in financial services; they are not predefined deliverables. The list is
not exhaustive and will evolve with community interest.

| Topic | Illustrative discussion question |
| - | - |
| **Auditability and operational control** | If a connection drops after an order is submitted, what can the client establish about the outcome? |
| **Data lineage and citation** | Can a reader trace a reported figure to the filing and reporting period it came from? |
| **Data handling** | When a result combines licensed market data with a public filing, can the client tell which data the restriction applies to? |
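
To make the auditability question concrete, the minimal sketch below classifies what a client can establish from a single `tools/call`
exchange. It assumes standard JSON-RPC request and response objects; the `submit_order` tool, the `clientOrderRef` argument, the outcome
labels, and the audit record layout are hypothetical and are not defined by MCP or FSIG.

```python
from typing import Any, Optional


def classify_outcome(request: dict[str, Any], response: Optional[dict[str, Any]]) -> str:
    """Return a hypothetical outcome label for one tools/call exchange."""
    if response is None or response.get("id") != request["id"]:
        # No matching response: the server may or may not have executed the call.
        return "unknown"
    if "error" in response:
        return "protocol_error"  # JSON-RPC error object
    if response["result"].get("isError", False):
        return "tool_error"  # the tool reported a failure in its result
    return "completed"


def audit_record(request: dict[str, Any], response: Optional[dict[str, Any]]) -> dict[str, Any]:
    """Build a hypothetical record for later review or incident investigation."""
    params = request["params"]
    return {
        "request_id": request["id"],
        "tool": params["name"],
        "arguments": params.get("arguments", {}),
        "outcome": classify_outcome(request, response),
    }


# Hypothetical tool name and client-generated reference.
order_request = {
    "jsonrpc": "2.0",
    "id": 7,
    "method": "tools/call",
    "params": {"name": "submit_order", "arguments": {"clientOrderRef": "ref-001"}},
}

# The connection dropped before any response arrived.
print(audit_record(order_request, None)["outcome"])  # prints "unknown"
```

In this sketch a dropped connection yields `unknown` rather than a failure, because the order may still have been accepted. A
client-generated reference is one way to reconcile the outcome later, assuming the server supports looking orders up by it.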

## Changelog

| Date | Change |
| - | - |
| 2026-11-20 | Proposed clarification of problem-first scope, existing-solution discovery, and WG-led escalation; subject to Core Maintainer approval |
| 2026-06-25 | Initial charter |