# Scientific Computing Charter
Source: https://modelcontextprotocol.io/community/interest-groups/scientific-computing

Charter for the MCP Scientific Computing Interest Group.

## Group Type

**Interest Group**

## Mission Statement

The Scientific Computing Interest Group explores how MCP is used in scientific and engineering
workflows. The group gathers use cases from research and industry practitioners to identify gaps
that would warrant extension development or protocol improvements. These findings may lead to the
formation of working groups.

## Scope

### In Scope

* **Quantities, units, uncertainty**: representing physical quantities in tool inputs and outputs with
  units of measure, dimensional information, quantity kinds, and uncertainty, so that agents and
  clients can establish guardrails that enforce physical constraints
* **Reproducibility and provenance**: capturing the parameters, software and solver versions, and other
  inputs needed to reproduce computational results obtained through MCP
* **Arrays and numerical datasets**: conveying arrays, tensors, tabular data, and datasets that are too
  large for a model's context, including how such payloads are referenced and passed to tools
* **Long-running computation**: simulations, solver runs, and batch or HPC job submission, and how
  they map onto MCP's tasks architecture for asynchronous execution, progress reporting, and cancellation
* **Interoperability with existing scientific standards**: how MCP should relate to established
  domain formats, vocabularies, and ontologies rather than reinvent them
* **Cross-domain use-case determination**: collecting requirements from physics, chemistry, biology,
  earth and climate science, astronomy, and engineering, and identifying those that recur across domains
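
The arrays and numerical datasets item can be made concrete with a minimal sketch: a large array stays
on the server, and only a small descriptor travels through the model's context and back into a later
tool call. The `dataset://` URI scheme, the descriptor fields, and the `put_array` and `mean_tool`
helpers are hypothetical names chosen for illustration; none of them is defined by MCP or by this group.

```python
import hashlib
import json
from array import array

# Assumption: an in-memory dict stands in for server-side storage.
_STORE = {}


def put_array(values, unit):
    """Hypothetical helper: store values and return a small descriptor."""
    data = array("d", values)  # packed C doubles
    digest = hashlib.sha256(data.tobytes()).hexdigest()
    uri = f"dataset://sha256/{digest}"  # assumed URI scheme
    _STORE[uri] = data
    return {
        "uri": uri,
        "dtype": "float64",
        "shape": [len(data)],
        "unit": unit,
        "summary": {"min": min(data), "max": max(data)},
    }


def mean_tool(ref):
    """Hypothetical tool: resolve the reference server-side and reduce it."""
    data = _STORE[ref["uri"]]
    return {"value": sum(data) / len(data), "unit": ref["unit"]}


ref = put_array((float(i) for i in range(100_000)), unit="K")
descriptor_size = len(json.dumps(ref))  # what the model would actually see
result = mean_tool(ref)
print(descriptor_size, result)
```

Deriving the URI from a content hash is one possible choice: identical bytes map to the same
reference, which also helps when recording which inputs produced a result.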
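
For the long-running computation item, a rough sketch of the lifecycle is to submit a job, poll its
status and progress, and cancel it on request. This uses plain `asyncio` as a stand-in for a scheduler,
not an MCP SDK. The `Job` record, its status strings, and the Newton iteration playing the role of a
solver are illustrative assumptions rather than the tasks specification.

```python
import asyncio
from dataclasses import dataclass
from typing import Optional


@dataclass
class Job:
    """Hypothetical job record; the status strings are assumptions."""
    status: str = "working"
    progress: float = 0.0
    result: Optional[float] = None


async def run_solver(job, steps):
    """Stand-in solver: Newton iteration toward the square root of 2."""
    x = 1.0
    try:
        for i in range(steps):
            x = 0.5 * (x + 2.0 / x)
            job.progress = (i + 1) / steps
            await asyncio.sleep(0)  # yield so polling and cancellation can run
    except asyncio.CancelledError:
        job.status = "cancelled"
        raise
    except Exception:
        job.status = "failed"
        raise
    job.result = x
    job.status = "completed"


async def main():
    short_job, long_job = Job(), Job()
    short_task = asyncio.create_task(run_solver(short_job, 10))
    long_task = asyncio.create_task(run_solver(long_job, 1_000_000))
    while short_job.status == "working":  # poll until a terminal status
        await asyncio.sleep(0)
    await short_task
    long_task.cancel()  # request cancellation of the unfinished job
    await asyncio.gather(long_task, return_exceptions=True)
    return short_job, long_job


short_job, long_job = asyncio.run(main())
print(short_job.status, long_job.status)  # completed cancelled
```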

### Out of Scope

* **Defining scientific data formats or vocabularies**: unit systems, file formats, and domain
  ontologies are maintained by existing standards bodies and communities; this group discusses how
  MCP interoperates with them, not how they should be designed
* **Building or maintaining domain MCP servers**: individual servers for a particular software package,
  code, or dataset are valuable inputs to the group's use-case gathering, but building them is not
  protocol work
* **Authorization and identity mechanics**: OAuth flows, scopes, and token handling belong to the
  [Authorization IG](/community/interest-groups/auth)

### Related Groups

* **[Tasks and Events WG](/community/working-groups/tasks-events)**: tasks are the foundation for long-running
  simulation and job-submission workflows in high-performance computing
* **[Interceptors WG](/community/working-groups/interceptors)**: interceptors are a potential
  implementation path for validating correctness and normalizing units between clients and servers
* **[File Uploads WG](/community/working-groups/file-uploads)**: file upload handling must account for
  input datasets, mesh and geometry files, and other large files
* **[Progressive Disclosure WG](/community/working-groups/progressive-disclosure)**: scientific servers often
  expose large, hierarchical tool surfaces that motivate organization beyond flat lists
* **[Registry WG](/community/working-groups/registry)**: publishing and discovering servers for shared
  scientific software and datasets intersects with registry metadata
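
As a minimal sketch of the kind of check an interceptor might perform, the function below converts
tool arguments to the units a server expects and rejects arguments whose dimensions do not match. The
`{value, uncertainty, unit}` shape, the small unit table, and the `normalize` and `intercept` names are
hypothetical, and the sketch assumes purely multiplicative units (offset scales such as degrees Celsius
are not handled).

```python
# Assumption: unit -> (scale to SI, exponents of mass, length, time).
UNITS = {
    "Pa": (1.0, (1, -1, -2)),
    "kPa": (1e3, (1, -1, -2)),
    "bar": (1e5, (1, -1, -2)),
    "m": (1.0, (0, 1, 0)),
}


def normalize(quantity, target_unit):
    """Convert a quantity to target_unit, or raise if dimensions differ."""
    scale, dims = UNITS[quantity["unit"]]
    target_scale, target_dims = UNITS[target_unit]
    if dims != target_dims:
        raise ValueError(f"cannot convert {quantity['unit']} to {target_unit}")
    factor = scale / target_scale
    # A linear rescaling multiplies the value and its uncertainty alike.
    return {
        "value": quantity["value"] * factor,
        "uncertainty": quantity["uncertainty"] * factor,
        "unit": target_unit,
    }


def intercept(arguments, expected_units):
    """Hypothetical hook: normalize known quantities, pass the rest through."""
    return {
        name: normalize(arg, expected_units[name]) if name in expected_units else arg
        for name, arg in arguments.items()
    }


args = {"pressure": {"value": 2.0, "uncertainty": 0.25, "unit": "bar"}, "label": "run-a"}
checked = intercept(args, {"pressure": "Pa"})
print(checked["pressure"])  # {'value': 200000.0, 'uncertainty': 25000.0, 'unit': 'Pa'}
```

A dimension check alone cannot distinguish quantities that share dimensions, such as torque and energy,
which is where quantity kinds would add a further guardrail.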

## Leadership

| Role | Name | Organization | GitHub | Term |
| - | - | - | - | - |
| Facilitator | Cory Kinney | — | [@corykinney](https://github.com/corykinney) | Initial |

## Operations

| Meeting | Frequency | Duration | Purpose |
| - | - | - | - |
| Working Session | TBD | TBD | Use-case sharing, technical discussion |

Open to anyone. Join the [#scientific-computing-ig](https://discord.com/channels/1358869848138059966/1540132675174535228) channel on the
[MCP Contributors Discord](/community/communication#discord).

## Discussion Topics

The following themes form the IG's initial agenda. This list is not exhaustive and will evolve as the
group identifies new areas of interest.

| Item | Name | Status | Champion |
| - | - | - | - |
| — | Quantities extension: units, dimensions, and semantics in tool schemas | Open | — |
| — | Reproducibility: provenance and versioning metadata for computed results | Open | — |
| — | Standards interoperability: relating MCP to existing scientific formats and vocabularies | Open | — |
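
To illustrate the reproducibility topic, here is one possible provenance record that captures the
solver version, parameters, runtime, and input digests, then hashes them into a single fingerprint. The
field names, the `provenance` helper, and the `example-solver` values are hypothetical; the topic is
open and no schema has been defined here.

```python
import hashlib
import json
import platform


def provenance(solver, version, parameters, inputs):
    """Hypothetical helper: build a record and a fingerprint of its contents."""
    record = {
        "solver": {"name": solver, "version": version},
        "parameters": parameters,
        "runtime": {"python": platform.python_version()},
        # Store digests of the input bytes rather than the bytes themselves.
        "inputs": {
            name: hashlib.sha256(data).hexdigest() for name, data in inputs.items()
        },
    }
    # Sorted keys make the serialization independent of insertion order.
    canonical = json.dumps(record, sort_keys=True, separators=(",", ":"))
    fingerprint = hashlib.sha256(canonical.encode("utf-8")).hexdigest()
    return {**record, "fingerprint": fingerprint}


mesh = {"mesh": b"placeholder mesh bytes"}  # assumed input file contents
first = provenance("example-solver", "1.0", {"tol": 1e-8, "steps": 500}, mesh)
again = provenance("example-solver", "1.0", {"steps": 500, "tol": 1e-8}, mesh)
newer = provenance("example-solver", "1.1", {"tol": 1e-8, "steps": 500}, mesh)
print(first["fingerprint"] == again["fingerprint"])  # True
print(first["fingerprint"] == newer["fingerprint"])  # False
```

A matching fingerprint only shows that the recorded inputs agree; unrecorded factors such as hardware or
random seeds could still change the result.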

## Changelog

| Date | Change |
| - | - |
| 2026-08-24 | Initial charter |