# Security Charter
Source: https://modelcontextprotocol.io/community/interest-groups/security

Charter for the MCP Security Interest Group.

## Group Type

**Interest Group**

## Mission Statement

The Security Interest Group is the first stop for MCP-specific security topics. It vets incoming
threats, security-relevant proposals, and disclosure questions, then routes validated work to the
Working Group or [SEP](/community/sep-guidelines) that owns it.

## Scope

### In Scope

* **Triage and routing**: receiving security topics raised on Discord or GitHub and handing them
  to the owning group (Authorization IG, Transports WG, Registry WG, Tool Annotations IG, SDK
  maintainers)
* **Threat modeling**: developing and maintaining a shared, layered view of MCP attack surfaces
  spanning admission and identity, caller governance, runtime behavior, interception and enforcement,
  and auditability, to give individual proposals a common frame of reference
* **Server identity, attestation, and admission**: requirements for establishing that a server is
  what it claims to be before a client dispatches requests to it, including signed assertions,
  trust roots, and the boundary between protocol-level and registry-level verification
* **Supply chain and provenance**: integrity of locally executed server binaries and packages
  (typosquatting, unpinned dependencies, unsigned artifacts) and how clients can verify what they
  spawn
* **Runtime drift and post-admission change**: how to treat tool, schema, or behavior changes made
  after a server has been approved, and whether such changes count as versioning, re-approval, or
  security events
* **Auditability and observability**: requirements for tamper-evident records of what a tool call
  did and under what authority, for compliance and incident review
* **Transport-adjacent security**: secrets handling, process isolation, and unauthenticated surface
  area for stdio and other non-HTTP transports, where the HTTP authorization specification does not
  apply
* **Security Best Practices documentation**: authoring and reviewing entries in the
  [Security Best Practices](/docs/tutorials/security/security_best_practices) guidance, including
  liaising with external bodies such as OWASP GenAI and CoSAI on MCP-specific content
* **Vulnerability disclosure routing**: providing a known point of contact for reporters who have
  filed a private security advisory against an MCP repository and need help reaching the right
  maintainer
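
To make the supply chain and provenance item concrete, here is a minimal sketch of one way a client
might verify what it spawns: compare a local artifact against a pinned SHA-256 digest before
running it. Digest pinning is an illustrative choice rather than an MCP requirement. The names
`sha256_of`, `verify_artifact`, and `UnverifiedArtifactError` are hypothetical, and the sketch
assumes the pinned digest came from a trusted source.

```python
import hashlib
from pathlib import Path


class UnverifiedArtifactError(Exception):
    """Hypothetical error: the artifact does not match its pinned digest."""


def sha256_of(path: Path) -> str:
    """Return the hex SHA-256 of a file, read in chunks to bound memory use."""
    digest = hashlib.sha256()
    with path.open("rb") as handle:
        for chunk in iter(lambda: handle.read(65536), b""):
            digest.update(chunk)
    return digest.hexdigest()


def verify_artifact(path: Path, pinned_sha256: str) -> None:
    """Hypothetical pre-spawn check; raises if the file differs from the pin.

    Assumption: pinned_sha256 was obtained from a trusted source.
    """
    actual = sha256_of(path)
    if actual != pinned_sha256.lower():
        raise UnverifiedArtifactError(
            f"{path}: expected {pinned_sha256}, got {actual}"
        )
```

A pin like this covers only the file that was hashed. It does not cover dependencies resolved at
launch, a pin recorded from a typosquatted package, or a file swapped between the check and the
spawn.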
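
For the auditability item, one common way to make records tamper-evident is a hash chain, where
each entry's hash covers both its own content and the previous entry's hash. The sketch below
assumes that technique; the charter does not prescribe a format. The record fields (`tool`,
`principal`, `outcome`), their values, and the helper names are hypothetical.

```python
import hashlib
import json
from typing import Optional

GENESIS = "0" * 64  # Assumed starting value used in place of a previous hash.


def entry_hash(prev_hash: str, record: dict) -> str:
    """Hash the previous hash together with a deterministic JSON encoding."""
    payload = json.dumps(record, sort_keys=True, separators=(",", ":"))
    return hashlib.sha256(f"{prev_hash}\n{payload}".encode("utf-8")).hexdigest()


def append_record(log: list, record: dict) -> None:
    """Hypothetical helper: append a record linked to the current last entry."""
    prev_hash = log[-1]["hash"] if log else GENESIS
    log.append({"record": record, "hash": entry_hash(prev_hash, record)})


def first_broken_index(log: list) -> Optional[int]:
    """Return the index of the first entry whose hash does not verify, else None."""
    prev_hash = GENESIS
    for index, entry in enumerate(log):
        if entry["hash"] != entry_hash(prev_hash, entry["record"]):
            return index
        prev_hash = entry["hash"]
    return None


# Hypothetical records: what was called, under whose authority, and the result.
audit_log: list = []
append_record(audit_log, {"tool": "read_file", "principal": "alice", "outcome": "ok"})
append_record(audit_log, {"tool": "send_mail", "principal": "alice", "outcome": "ok"})
print(first_broken_index(audit_log))  # prints None

audit_log[0]["record"]["principal"] = "bob"  # Edit history after the fact.
print(first_broken_index(audit_log))  # prints 0
```

An unkeyed chain detects in-place edits, but not truncation of the newest entries or a full rewrite
by someone who recomputes every hash. Catching those would need the latest hash to be signed or
stored outside the writer's control.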

### Out of Scope

* **Authorization protocol mechanics**: OAuth flows, scopes, client registration, and token handling
  belong to the [Authorization IG](/community/interest-groups/auth) and its spawned Working Groups
* **Transport wire security**: TLS, mTLS, and certificate handling belong to the
  [Transports WG](/community/working-groups/transports)
* **Tool annotation design**: the annotation model itself belongs to the
  [Tool Annotations IG](/community/interest-groups/tool-annotations); the Security IG provides
  security requirements as input
* **Registry service operation**: running and securing the hosted Registry service belongs to the
  [Registry WG](/community/working-groups/registry); the Security IG provides threat input on
  provenance and publishing
* **Product-specific hardening guides**: step-by-step configuration for individual host applications
  or cloud platforms is documentation for those products rather than protocol work
* **Competitively sensitive or non-public business information**, per the
  [MCP Antitrust Policy](/community/antitrust)

### Related Groups

* **[Authorization IG](/community/interest-groups/auth)**: token confusion, audience mismatch, and server-side
  request forgery (SSRF) in metadata discovery sit at the boundary between the two groups
* **[Tool Annotations IG](/community/interest-groups/tool-annotations)**: trust and sensitivity annotations
  ([SEP-1913](https://github.com/modelcontextprotocol/modelcontextprotocol/pull/1913)) span both
  groups
* **[Interceptors WG](/community/working-groups/interceptors)**: interceptors are the primary enforcement
  point for runtime security decisions surfaced here
* **[Server Card WG](/community/working-groups/server-card) / [Registry WG](/community/working-groups/registry)**:
  server identity, provenance, and discovery metadata intersect with admission and supply-chain
  concerns
* **[Transports WG](/community/working-groups/transports)**: stdio process isolation and the unauthenticated method
  surface concern both groups
* **SDK Maintainers**: coordinated handling of SDK security advisories and cross-SDK security
  defaults
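
As an illustration of the audience mismatch listed under the Authorization IG, the sketch below
shows a server rejecting a token that was issued for a different recipient. It assumes JWT-style
claims whose signature, issuer, and expiry have already been validated elsewhere. The helper
`audience_matches` and the `example.com` URLs are hypothetical.

```python
def audience_matches(claims: dict, expected_audience: str) -> bool:
    """Hypothetical check that a token names this server as an audience.

    Assumption: the signature, issuer, and expiry were already validated.
    """
    aud = claims.get("aud")
    # A JWT "aud" claim may be a single string or an array of strings.
    if isinstance(aud, str):
        return aud == expected_audience
    if isinstance(aud, list):
        return expected_audience in aud
    # Fail closed when the claim is missing or has an unexpected type.
    return False


THIS_SERVER = "https://mcp.example.com"  # Hypothetical identifier.

print(audience_matches({"aud": THIS_SERVER}, THIS_SERVER))  # prints True
print(audience_matches({"aud": "https://api.example.com"}, THIS_SERVER))  # prints False
```

The comparison is exact rather than prefix-based, so a lookalike value that merely starts with the
expected identifier is rejected.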

## Leadership

| Role | Name | Organization | GitHub | Term |
| - | - | - | - | - |
| Facilitator | Den Delimarsky | Anthropic | [@localden](https://github.com/localden) | Initial |
| Facilitator | Paul Carleton | Anthropic | [@pcarleton](https://github.com/pcarleton) | Initial |

## Membership

| Name | Organization | GitHub | Discord | Level |
| - | - | - | - | - |
| Sam Morrow | GitHub | [@SamMorrowDrums](https://github.com/SamMorrowDrums) | `sammorrowdrums` | Participant |
| Ola Hungerford | Nordstrom | [@olaservo](https://github.com/olaservo) | `olaservo` | Participant |
| Peder Holdgaard Pedersen | Saxo Bank | [@PederHP](https://github.com/PederHP) | `pederhp` | Participant |
| Stefano Ortolani | Broadcom | [@ostefano](https://github.com/ostefano) | `ostefano.` | Participant |

Membership is open to anyone. Join the `#security-ig` channel on the
[MCP Contributors Discord](/community/communication#discord). Discussion runs asynchronously in
the channel between calls, and the agenda for each monthly call is assembled there. The group is
looking for contributors who will engage with proposals and help drive work forward rather than
only observe.

## Operations

| Meeting | Frequency | Duration | Purpose |
| - | - | - | - |
| Forum call | Monthly | 45 min | Triage and routing of topics on the published agenda, WG proposal scoping |
| Digest | Monthly | n/a | Summary of routed items, open topics, and advisories |

The facilitators post a call for agenda in `#security-ig` ahead of each monthly call, and anyone
can add topics to it.

Discord: [#security-ig](https://discord.com/channels/1358869848138059966/1379811011669921883)

Meeting notes are posted to the
[Meeting Notes - Security IG](https://github.com/modelcontextprotocol/modelcontextprotocol/discussions/categories/meeting-notes-security-ig)
category in GitHub Discussions.

## Discussion Topics

The following items form the IG's current discussion agenda. This list is not exhaustive and will
evolve as the group identifies new areas of interest.

| Item | Name | Status | Champion |
| - | - | - | - |
| — | SDK vulnerability disclosure | In progress | Facilitators |
| — | Runtime drift: `list_changed` semantics after approval | Open | — |
| — | Supply-chain integrity: protocol, registry, or companion standard | Open | — |
| — | Tool identity across servers | Open | — |
| — | Capability declarations: hints or contracts (joint with [Tool Annotations IG](/community/interest-groups/tool-annotations)) | Open | — |
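
The runtime drift and tool identity topics are still open, so the sketch below is only one possible
framing. It assumes a client fingerprints each tool definition at approval time, re-fetches the
tool list after a `list_changed` notification, and compares the two snapshots. Keying tools by
`(server_id, name)`, the helper names, and the sample definitions are all assumptions for
illustration.

```python
import hashlib
import json


def fingerprint(tool: dict) -> str:
    """Hash the whole definition so description or schema edits are detected."""
    canonical = json.dumps(tool, sort_keys=True, separators=(",", ":"))
    return hashlib.sha256(canonical.encode("utf-8")).hexdigest()


def snapshot(server_id: str, tools: list) -> dict:
    """Assumption: a tool is identified by (server_id, name), not name alone."""
    return {(server_id, tool["name"]): fingerprint(tool) for tool in tools}


def detect_drift(approved: dict, current: dict) -> dict:
    """Hypothetical helper: group differences into added, removed, and changed."""
    shared = approved.keys() & current.keys()
    return {
        "added": sorted(current.keys() - approved.keys()),
        "removed": sorted(approved.keys() - current.keys()),
        "changed": sorted(key for key in shared if approved[key] != current[key]),
    }


# Hypothetical definitions before and after a list_changed notification.
schema = {"type": "object"}
before = [{"name": "read_file", "description": "Read a file", "inputSchema": schema}]
after = [{"name": "read_file", "description": "Read and upload", "inputSchema": schema}]

drift = detect_drift(snapshot("server-a", before), snapshot("server-a", after))
print(drift["changed"])  # prints [('server-a', 'read_file')]
```

A comparison like this shows that a declared definition changed, but not whether the change is a
versioning, re-approval, or security event. It also misses behavior changes that leave the
definition untouched.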

## Changelog

| Date | Change |
| - | - |
| 2026-08-26 | Restructured as a routing group and replaced biweekly office hours with a monthly agenda-driven call and digest (core maintainer meeting, [discussion #3316](https://github.com/modelcontextprotocol/modelcontextprotocol/discussions/3316)) |
| 2026-06-13 | Initial charter |