# Tool Annotations Charter
Source: https://modelcontextprotocol.io/community/interest-groups/tool-annotations

Charter for the MCP Tool Annotations Interest Group.

## Group Type

**Interest Group**

## Mission Statement

The Tool Annotations Interest Group (IG) explores how tool annotations enable safe, usable agentic systems across the MCP ecosystem. At the time of this charter, six independent Specification Enhancement Proposals (SEPs) propose annotation changes. Each solves a real problem, but together they lack the coherent, cross-cutting perspective that a dedicated group can bring. The IG gathers use cases from server and client authors, evaluates existing and proposed annotations, and considers the long-term future of the annotation model, including whether runtime annotations, tool response annotations, and other extensions belong in the protocol.

## Scope

### In Scope

* **Evaluation of existing annotations**: Assess whether the current set of tool annotations (`readOnlyHint`, `destructiveHint`, `idempotentHint`, `openWorldHint`) adequately serves server and client authors
* **Discussion of proposed annotations**: Review and provide feedback on SEPs proposing new or modified tool annotations (trust/sensitivity, agency, model preferences, and others)
* **Future of the annotation model**: Explore whether runtime annotations, tool response annotations, or structural changes to the annotation system are worth adding to the protocol
* **Use-case gathering**: Collect real-world use cases from server authors, client authors, and host applications to ground annotation decisions in practical needs
* **Problem statements and recommendations**: Produce recommendations for Working Groups or SEP authors on annotation design, coherence, and prioritization
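
To ground the evaluation of existing annotations, the sketch below shows one way a client might read the four current hints. The defaults for omitted hints follow the MCP specification (`readOnlyHint` and `idempotentHint` default to false, `destructiveHint` and `openWorldHint` default to true). The tool definitions, the `Hints` type, the helper functions, and the confirmation policy are hypothetical and are not part of any SDK or IG recommendation.

```python
from dataclasses import dataclass
from typing import Any, Mapping


@dataclass(frozen=True)
class Hints:
    """Hypothetical client-side view of a tool's annotations."""
    read_only: bool
    destructive: bool
    idempotent: bool
    open_world: bool


def resolve_hints(tool: Mapping[str, Any]) -> Hints:
    """Hypothetical helper: fill in defaults for any omitted hint."""
    ann = tool.get("annotations", {})
    read_only = ann.get("readOnlyHint", False)
    return Hints(
        read_only=read_only,
        # destructiveHint is only meaningful for tools that are not read-only.
        destructive=not read_only and ann.get("destructiveHint", True),
        idempotent=ann.get("idempotentHint", False),
        open_world=ann.get("openWorldHint", True),
    )


def needs_confirmation(tool: Mapping[str, Any], server_trusted: bool) -> bool:
    """Assumed policy: prompt unless a trusted server marks the tool non-destructive."""
    if not server_trusted:
        return True  # Hints from an untrusted server are ignored.
    return resolve_hints(tool).destructive


# Hypothetical tool definitions, trimmed to the fields used here.
search = {"name": "search_docs", "annotations": {"readOnlyHint": True}}
unannotated = {"name": "run_task"}

print(needs_confirmation(search, server_trusted=True))       # False
print(needs_confirmation(search, server_trusted=False))      # True
print(needs_confirmation(unannotated, server_trusted=True))  # True
```

Because the defaults are cautious, an unannotated tool is treated as potentially destructive. Hints are claims made by the server rather than guarantees, so this sketch relies on them only when the server is trusted.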

### Out of Scope

* **Binding specification changes**: The IG produces recommendations, not binding decisions; specification changes are made through the SEP process
* **Implementation work**: Building SDK features or reference implementations is not the IG's primary purpose, though prototypes may be explored in the [experimental repo](https://github.com/modelcontextprotocol/experimental-ext-tool-annotations)
* **Non-annotation tool changes**: Changes to tool discovery, invocation, or lifecycle that do not relate to annotations
* **Resource annotations**: Resource-level annotation work is related but tracked separately, unless it directly intersects with tool annotation design

### Related Groups

* **Security IG** - Trust and sensitivity annotations ([SEP-1913](https://github.com/modelcontextprotocol/modelcontextprotocol/pull/1913)) span both groups' interests
* **[Skills Over MCP WG](/community/working-groups/skills-over-mcp)** - Skill-level metadata may interact with tool annotations for discovery and filtering

## Leadership

| Role | Name | Organization | GitHub | Term |
| - | - | - | - | - |
| Facilitator | Sam Morrow | GitHub | [@SamMorrowDrums](https://github.com/SamMorrowDrums) | Initial |
| Facilitator | Robert Reichel | OpenAI | [@rreichel3](https://github.com/rreichel3) | Initial |

## Membership

| Name | Organization | GitHub | Discord | Level |
| - | - | - | - | - |
| Sam Morrow | GitHub | [@SamMorrowDrums](https://github.com/SamMorrowDrums) | | Facilitator |
| Robert Reichel | OpenAI | [@rreichel3](https://github.com/rreichel3) | | Facilitator |
| Matt Carey | Anthropic | [@mattzcarey](https://github.com/mattzcarey) | | Participant |
| Kapil Sharma | Microsoft | [@kapil8811](https://github.com/kapil8811) | | Participant |
| Connor Peet | Microsoft | [@connor4312](https://github.com/connor4312) | | Participant |
| Ola Hungerford | Nordstrom | [@olaservo](https://github.com/olaservo) | | Participant |
| Gökhan Arkan | GitHub | [@gokhanarkan](https://github.com/gokhanarkan) | | Participant |
| Joanna Krzek-Lubowiecka | GitHub | [@joannakl](https://github.com/joannakl) | | Participant |
| Maxi Boch | Independent | [@maxiboch](https://github.com/maxiboch) | maxiboch | Participant |

## Operations

| Meeting | Frequency | Duration | Purpose |
| - | - | - | - |
| Discussion | TBD | TBD | Use-case sharing, annotation review, open Q&A |

Discord: [#tool-annotations-ig](https://discord.com/channels/1358869848138059966/1482836798517543073)

## Discussion Topics

The following SEPs and themes form the IG's initial discussion agenda. This list is not exhaustive and will evolve as the group identifies new areas of interest.

### Active SEPs Under Discussion

| SEP | Title | Status | Author |
| - | - | - | - |
| [SEP-1862](https://github.com/modelcontextprotocol/modelcontextprotocol/pull/1862) | Tool Resolution (preflight checks) | Draft | [@SamMorrowDrums](https://github.com/SamMorrowDrums) |
| [SEP-1913](https://github.com/modelcontextprotocol/modelcontextprotocol/pull/1913) | Trust and Sensitivity Annotations | Draft | [@SamMorrowDrums](https://github.com/SamMorrowDrums), [@rreichel3](https://github.com/rreichel3) |
| [SEP-1984](https://github.com/modelcontextprotocol/modelcontextprotocol/pull/1984) | Comprehensive Tool Annotations | Draft | [@sambhav](https://github.com/sambhav) |
| [SEP-2417](https://github.com/modelcontextprotocol/modelcontextprotocol/pull/2417) | Model Preferences for Tools | Draft | [@ProductOfAmerica](https://github.com/ProductOfAmerica) |

### Open Questions

* Should runtime annotations (annotations that change between invocations) be added to the protocol?
* Are additional static annotations worth standardizing, and if so, which ones serve both server and client authors?
* Should tool *response* annotations be added to the protocol?
* How should annotations interact with trust, security, and human-in-the-loop requirements?
* What is the right level of granularity: a few well-defined hints, or a richer, extensible vocabulary?
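
The question about runtime annotations can be illustrated with a minimal sketch, assuming a hypothetical tool whose `action` argument selects either a read or a delete. A static annotation must describe the worst case for every call, while a per-invocation one could depend on the arguments. The `resolve_for_call` and `prompts_user` helpers and the prompting policy are assumptions for illustration; they do not reflect the design of any SEP listed in this charter.

```python
from typing import Any, Mapping

# Static hints for a hypothetical tool: they must cover its most dangerous action.
STATIC_HINTS = {"readOnlyHint": False, "destructiveHint": True}


def resolve_for_call(arguments: Mapping[str, Any]) -> Mapping[str, bool]:
    """Hypothetical runtime resolution: derive hints from one call's arguments."""
    if arguments.get("action") == "read":
        return {"readOnlyHint": True}
    return STATIC_HINTS  # Any other action falls back to the worst case.


def prompts_user(hints: Mapping[str, bool]) -> bool:
    """Assumed client policy: confirm calls that may be destructive."""
    if hints.get("readOnlyHint", False):
        return False
    return hints.get("destructiveHint", True)


calls = [{"action": "read"}, {"action": "read"}, {"action": "delete"}]

# Count how many calls would require confirmation under each model.
static_prompts = sum(prompts_user(STATIC_HINTS) for _ in calls)
runtime_prompts = sum(prompts_user(resolve_for_call(call)) for call in calls)

print(static_prompts, runtime_prompts)  # 3 1
```

In this sketch the runtime model avoids prompting on harmless calls, but the client must obtain the hints before each invocation and still decide whether to trust them.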

## Resources

* [Tool Annotations as Risk Vocabulary](https://blog.modelcontextprotocol.io/posts/2026-03-16-tool-annotations/) - blog post framing the motivation for this work
* [Experimental repo](https://github.com/modelcontextprotocol/experimental-ext-tool-annotations) - repository for the Tool Annotations Interest Group

## Changelog

| Date | Change |
| - | - |
| 2026-04-20 | Initial charter |